Agents

Designing, building, and running AI agents with Claude.

Article
Oct 8, 2026

Building effective agent automations

A reference implementation walkthrough for a scheduled Claude Managed Agents automation, with the config files and six rules for avoiding common failure modes.

Claude Platform

Article
Oct 7, 2026

Automating eval design and hillclimbing with Claude

Principles for designing evals and hillclimbing against them without fooling yourself, and how the claude-api skill's build-eval and hillclimb commands put them to work.

Claude Platform

Article
Oct 5, 2026

How Cresta turned CX expertise into an agent builder on the Claude Agent SDK

See how Cresta built Conductor, an agent that builds other agents, on the Claude Agent SDK, and how the team evaluates it with every new Claude model.

Claude Platform

Webinar
On demand

Building with the Claude 5.5 Family: Choosing the Right Model and Getting More from Every Token

Claude Sonnet 5.5 joins Opus 5.5 on the Claude Platform as a faster, lower-cost complement. In this session, Anthropic’s…

Webinar
On demand

Claude in Microsoft Foundry: Tool Integrations in Practice

A single well-crafted prompt only gets an agent so far. This session shows how to take agents further with tool integrations…

Claude Platform

Article
Sep 30, 2026

How Anthropic's sales team rebuilt inbound with Claude Managed Agents

Carl Johnson, a sales development leader at Anthropic, shares how a Claude-powered buying agent now responds to most inbound customers, and how that changed the way our sales team works.

Claude Platform

Article
Sep 29, 2026

Agents you can coach: how Asana builds human-agent teams with Claude

Arnab Bose, Chief Product Officer at Asana, on how Asana runs AI agents as teammates with scoped roles, shared memory, and work that everyone can see.

Claude Platform

Article
Sep 28, 2026

Automating eval design and hillclimbing with Claude

Principles for designing evals and hillclimbing against them without fooling yourself, and how the claude-api skill's build-eval and hillclimb commands put them to work.

Claude Platform

Article
Sep 28, 2026

Building with Claude Sonnet 5.5

When to choose Sonnet over Opus, what it costs, and how to tune it.

Claude Platform

Article
Sep 28, 2026

A new approach to agent security with Claude Managed Agents and NVIDIA

Note: This blog post has been updated from its original version to include additional technical details on Claude Managed Agents.

Claude Platform

Article
Sep 25, 2026

Build plugins for Claude

You can now submit plugins to the Claude directory through a new developer portal, track them through review, and see usage analytics once they’re live.

Claude apps