Best practices

Proven workflows and practical guides to help your team get more out of Claude, from first steps to advanced use.

Showing 12 of 257 resources

Article
Oct 30, 2025

Building AI agents for financial services

Financial institutions are deploying autonomous AI systems to improve operations while navigating regulatory complexity and risk. Here's how.

Claude Platform

Article
Oct 30, 2025

Building AI agents for healthcare and life sciences

AI agents are delivering measurable results in healthcare and life sciences while navigating the regulatory complexity and safety standards unique to these industries. Here's how.

Claude Platform

Article
Oct 30, 2025

Introduction to agentic coding

Move from pasting fragmented AI code snippets to deploying integrated features with agentic coding tools that understand your entire codebase.

Claude Code

Article
Oct 28, 2025

Fix software bugs faster with Claude

Turn debugging from detective work into systematic problem-solving. Analyze errors, trace root causes, and implement fixes faster.

Claude Code

Article
Oct 27, 2025

How to integrate APIs seamlessly

Build resilient API integrations from the start. Handle authentication, rate limits, and edge cases before they break production.

Claude Code

Webinar
On demand

Claude Code Best Practices: Power User Insights from Lightspeed Portfolio Companies

Join Anthropic for an intimate technical session on its best practices for getting the most from Claude Code. This…

Claude Code

Article
Oct 15, 2025

How to scale agentic coding across your engineering organization

As agentic coding tools mature, technical leaders are wrestling with a practical challenge: moving beyond isolated experiments to organization-wide adoption.

Claude Code

Guide
33 min read

The Enterprise AI Transformation Guide

Accelerate your enterprise AI transformation with proven strategies from Anthropic's customers and internal teams.

Claude Enterprise

Article
Oct 10, 2025

Build responsive web layouts

Generate responsive designs that work across all devices, without the trial and error.

Claude apps 1 more: Claude Code
Article
Oct 6, 2025

Optimize code performance quickly

Go from reactive profiling to proactive optimization. Find and fix bottlenecks in your codebase before they slow down production.

Claude Code

Article
Sep 29, 2025

Building agents with the Claude Agent SDK

The Claude Agent SDK is a collection of tools that helps developers build powerful agents on top of Claude Code. In this article, we walk through how to get started and share our best practices.

Claude Code 1 more: Claude Platform
Guide
33 min read

The Financial Services Guide to Building Autonomous AI Agents

Build secure, compliant AI agents for financial services with Claude and Amazon Bedrock. Includes use cases, blueprints, and timelines.

Claude Platform