Coding

Writing, reviewing, and shipping software with Claude.

Showing 12 of 146 resources

Webinar
On demand

Building with MCP and Claude Code: Sentry's 0 to 1 Story

Discover how leading organizations are transforming their workflows with the Model Context Protocol (MCP) and Claude Code. Join…

MCP 1 more: Claude Code
Article
Dec 1, 2025

What are the key benefits of transitioning to agentic coding for software development?

Agentic coding transforms how developers work: instead of suggesting code snippets, AI agents like Claude Code execute entire tasks autonomously. Discover the key benefits driving this shift and how to get started with Claude Code.

Claude Code

Article
Nov 25, 2025

Using CLAUDE.md files: Customizing Claude Code for your codebase

A practical guide to using CLAUDE.md files to get more out of Claude Code.

Claude Code

Article
Nov 17, 2025

How three YC startups built their companies with Claude Code

From non-technical founders winning government contracts to solo devs building at scale, here’s how agentic coding is rewriting the startup playbook.

Claude Code

Article
Nov 12, 2025

Improving frontend design through Skills

Best practices for building richer, more customized frontend designs with Claude and Skills.

Claude apps

Webinar
On demand

Transform Legacy Systems into Strategic Assets: Code Modernization with AI

Join Anthropic and Deloitte for a webinar on how leading enterprises are using agentic AI to accelerate modernization…

Claude Code

Article
Oct 30, 2025

How Brex improves code quality and productivity with Claude Code

Learn how Claude Code breaks down barriers between technical and non-technical teams by making programming easier and more accessible.

Claude Code

Article
Oct 30, 2025

Introduction to agentic coding

Move from fragmented AI code snippets to integrated, deployable features with agentic coding that understands your entire codebase.

Claude Code

Article
Oct 28, 2025

Fix software bugs faster with Claude

Turn debugging from detective work into systematic problem-solving. Analyze errors, trace root causes, and implement fixes faster.

Claude Code

Article
Oct 27, 2025

How to integrate APIs seamlessly

Build resilient API integrations from the start. Handle authentication, rate limits, and edge cases before they break production.

Claude Code

Article
Oct 20, 2025

Claude Code on the web

Claude Code

Webinar
On demand

Claude Code Best Practices: Power User Insights from Lightspeed Portfolio Companies

Join Anthropic for an intimate technical session covering its best practices for getting the most from Claude Code. This…

Claude Code
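
The "How to integrate APIs seamlessly" entry above names three concerns: authentication, rate limits, and edge cases. Here is a minimal sketch of one way to handle them, assuming Python 3.10+, a JSON API that accepts a bearer token, and a server that may send a numeric Retry-After header. It is not taken from that article. The `get_json` helper, its parameters, the set of retryable status codes, and the choice of exponential backoff are all hypothetical.

```python
import json
import time
import urllib.error
import urllib.request

# Assumption: these status codes are transient and safe to retry for a GET.
RETRYABLE = {429, 500, 502, 503, 504}


def get_json(url, token, max_attempts=4, base_delay=0.5,
             opener=urllib.request.urlopen, sleep=time.sleep):
    """Hypothetical helper: authenticated GET with exponential backoff."""
    # Assumption: the API uses bearer-token authentication.
    request = urllib.request.Request(
        url, headers={"Authorization": f"Bearer {token}"}
    )
    for attempt in range(max_attempts):
        is_last = attempt == max_attempts - 1
        delay = base_delay * 2 ** attempt  # Doubles on each attempt.
        try:
            with opener(request, timeout=10) as response:
                body = response.read()
            # Edge case: an empty body is not valid JSON, so return None.
            return json.loads(body) if body else None
        except urllib.error.HTTPError as err:
            # Non-retryable errors (e.g. 401) and the final failure propagate.
            if err.code not in RETRYABLE or is_last:
                raise
            # Prefer the server's delay when it is given in whole seconds.
            retry_after = err.headers.get("Retry-After", "")
            if retry_after.isdigit():
                delay = int(retry_after)
        except (urllib.error.URLError, TimeoutError):
            # Connection failures and timeouts use the computed backoff.
            if is_last:
                raise
        sleep(delay)
```

Passing `opener` and `sleep` as parameters lets a test simulate a 429 response or a dropped connection without touching the network or waiting in real time.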