Cost and ROI

Managing what Claude costs and measuring the value it returns.

Showing 13 of 24 resources

Article
Sep 24, 2026

Coding sessions are longer and use more context. Claude Opus 5.5 is built with that in mind.

Our latest Opus model is priced and trained to optimize costs for how developers code now.

Claude Code 1 more: Claude Enterprise
Webinar
On demand

Scaling Claude with Cost Controls

Join Anthropic for a practical session on Claude Enterprise cost controls. In 45 minutes, we'll make consumption-pricing spend…

Claude Enterprise

Webinar
On demand

Maximizing Value from Claude Code

The same completed task can cost two very different amounts depending on how you are using Claude Code. In this session, we'll…

Claude Code

Article
Sep 8, 2026

Reducing cost and improving performance with Claude Platform

Tuning prompt caching, instructions, and effort can reduce Claude's cost without sacrificing application performance.

Claude Platform

Webinar
On demand

How to control costs and show ROI for Claude Code on Google Cloud

Teams running Claude Code at scale eventually face the same two questions: what is this costing us, and are the results worth the…

Claude Code

Article
Aug 14, 2026

Maximizing the value of your Claude Code sessions

How to run efficient sessions that get the most value from every token.

Claude Code

Article
Aug 4, 2026

A guide to cost visibility and control in Claude

Learn how to optimize costs on Claude Enterprise with cost controls for IT admins.

Claude Enterprise

Article
Jul 2, 2026

Giving admins more visibility and control over Claude spend

New analytics and cost controls are available for Claude Enterprise.

Claude Enterprise

Article
Apr 9, 2026

The advisor strategy: Give agents an intelligence boost

Pair Opus as an advisor with Sonnet or Haiku as an executor to get near-Opus-level intelligence in your agents at a fraction of the cost.

Claude Platform

Article
Jan 29, 2026

Understand Claude Code’s impact with contribution metrics

Claude Code

Article
Aug 14, 2025

Prompt caching with Claude

Claude caches frequently used context between API calls, reducing costs and latency for long prompts.

Claude Platform

Article
Mar 13, 2025

Token-saving updates on the Anthropic API

Claude now offers cache-aware rate limits, simplified prompt caching, and token-efficient tool use to help developers increase throughput and cut costs.

Claude Platform

Article
Oct 8, 2024

Introducing the Message Batches API

Claude now offers a Message Batches API that processes large volumes of queries asynchronously at lower cost.

Claude Platform
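
Three of the cost levers in the listing above (prompt caching, batch processing, and pairing an advisor model with a cheaper executor) come down to simple arithmetic. Here is a minimal sketch of how each one might change the bill for the same workload. Every price, multiplier, token count, and function name is a hypothetical assumption for illustration, not a published rate or a Claude API, and the sketch models cost only, not output quality.

```python
from dataclasses import dataclass


@dataclass(frozen=True)
class Price:
    """Dollars per million input and output tokens."""
    input_per_mtok: float
    output_per_mtok: float


# Assumption: all prices and multipliers below are hypothetical placeholders.
ADVISOR = Price(10.0, 50.0)   # larger, more expensive model
EXECUTOR = Price(2.0, 10.0)   # smaller, cheaper model
CACHE_WRITE = 1.25            # input-price multiplier when the prefix is first cached
CACHE_READ = 0.10             # input-price multiplier when the cached prefix is reused
BATCH = 0.50                  # multiplier on the total for asynchronous batches


def cost(price, tokens_in, tokens_out):
    """Dollar cost of a given number of billed input and output tokens."""
    return (tokens_in * price.input_per_mtok
            + tokens_out * price.output_per_mtok) / 1_000_000


def baseline(price, calls, prefix, fresh, out):
    """Every call pays full price for the shared prefix plus its own input."""
    return calls * cost(price, prefix + fresh, out)


def cached(price, calls, prefix, fresh, out):
    """Assumption: one cache write, then a cache hit on every later call."""
    billed_prefix = prefix * (CACHE_WRITE + (calls - 1) * CACHE_READ)
    return cost(price, billed_prefix + calls * fresh, calls * out)


def batched(price, calls, prefix, fresh, out):
    """The baseline workload with a flat batch discount applied."""
    return BATCH * baseline(price, calls, prefix, fresh, out)


def advised(calls, consults, prefix, fresh, out):
    """The executor handles every call; the advisor is consulted `consults` times.

    Assumption: a consult uses the same token counts as a regular call.
    """
    return (baseline(EXECUTOR, calls, prefix, fresh, out)
            + baseline(ADVISOR, consults, prefix, fresh, out))


# Hypothetical workload: 100 calls sharing a 20,000-token prefix.
shape = dict(prefix=20_000, fresh=1_000, out=500)
print(f"baseline ${baseline(ADVISOR, 100, **shape):.2f}")  # baseline $23.50
print(f"cached   ${cached(ADVISOR, 100, **shape):.2f}")    # cached   $5.73
print(f"batched  ${batched(ADVISOR, 100, **shape):.2f}")   # batched  $11.75
print(f"advised  ${advised(100, 10, **shape):.2f}")        # advised  $7.05
```

Under these assumptions, caching pays off only when the prefix is reused: a single cached call costs more than an uncached one because of the write premium. Substitute current published rates and your own token counts before drawing conclusions.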
