Cybersecurity

Finding vulnerabilities and defending systems with Claude.

Showing 10 of 21 resources

Article
Jul 22, 2026

How Outtake built a cyber investigator on Claude

How Outtake keeps multi-hour agent sessions on track to uncover attack network operations.

Claude Code 1 more: Claude Platform
Article
Jul 21, 2026

How Anthropic secures its AI-native software development lifecycle

Anthropic Deputy CISO Jason Clinton details how the Security Engineering team secures an SDLC in which AI authors 80% of merged code.

Claude Code 2 more: Claude Tag and Claude Enterprise
Webinar
On demand

Claude Security: Putting Claude to Work for Defenders

The metric that matters for security teams today is time from scan to shipped fix. Claude Security is built around closing that…

Claude Security 1 more: Claude Code
(opens in new tab)
Article
May 27, 2026

Using LLMs to secure source code

We share best practices for working with Claude Opus to build a threat model, discover vulnerabilities in your codebase, and then verify, triage, and patch them.

Article
May 21, 2026

How our partners are putting Opus to work for cybersecurity

Learn how companies like Wiz, Palo Alto Networks, and Accenture are using Claude Opus to find and fix vulnerabilities faster and deploy AI defense at scale.

Claude Security 1 more: Claude Platform
Article
May 12, 2026

How Anthropic's cybersecurity team built a threat detection platform with Claude Code

Jackie Bow, technical lead for Anthropic's Detection Platform Engineering team, shares how her team uses Claude Code to build tools that automate alert triage, accelerate investigations, and transform how security analysts work.

Claude Code

Article
Apr 30, 2026

Claude Security is now in public beta

Claude Security is now in public beta for Claude Enterprise customers. Scan code for vulnerabilities and generate proposed fixes with Opus 4.7, on the Claude Platform, or through technology and services partners building with Claude.

Claude Security

Webinar
On demand

Long-Running Agents: How Outtake built a cyber investigator on Claude

AI is making it cheaper and faster for bad actors to operate online. In response, Outtake built a fleet of cyber agents to fight…

Claude Platform

Article
Apr 10, 2026

Preparing your security program for AI-accelerated offense

AI is changing the speed at which vulnerabilities are found and exploited. We're publishing an initial set of recommendations to shore up your defenses based on our own findings and security practices.

Claude Enterprise

Article
Aug 6, 2025

Automate security reviews with Claude Code

Claude Code
