Data and analytics
Exploring, analyzing, and visualizing data with Claude.
Introducing Claude Whiteboards, Claude Sheets, and Claude Data
Now you can brainstorm on whiteboards, build sheets, and share data directly in Claude.
Build live dashboards and animate explainers with Claude
Claude Dashboards and Claude Motion are now in beta. Docs, Slides, and Design are out of beta and on every Claude plan, including Free.
Self-service data analytics in Slack: how Anthropic deploys Claude Tag for ad-hoc questions
Claude Code for Data Engineering
Data engineers are well acquainted with fire drills. A pipeline breaks, but no one knows why or what's impacted downstream. A…
Claude for Marketing Ops and Analytics
Two members of Anthropic's marketing team, Ian Chan and Annabel Custer, will show the Claude Cowork workflows they run every…
How Anthropic enables self-service data analytics with Claude
Claude now creates interactive charts, diagrams and visualizations
Introducing the analysis tool in Claude.ai
Claude can now write and run JavaScript code directly in Claude.ai through the analysis tool, so it can analyze data precisely, surface insights in real time, and return mathematically accurate results.
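
Here is a minimal sketch of the kind of JavaScript such an analysis might involve: it parses a small CSV string and computes a count, total, and mean per group, so the numbers come from executed code. The data, the column names, and the parseCsv and summarize helpers are hypothetical, and nothing here reflects the analysis tool's own API or output.

```javascript
// Hypothetical data: contents and column names are assumptions for illustration.
const csv = `region,revenue
North,1200
South,950
North,800
South,1150`;

// Hypothetical helper: a minimal parser that assumes no quoted fields
// or embedded commas. Returns one object per row, keyed by column name.
function parseCsv(text) {
  const [header, ...lines] = text.trim().split("\n");
  const columns = header.split(",");
  return lines.map((line) => {
    const values = line.split(",");
    return Object.fromEntries(columns.map((name, i) => [name, values[i]]));
  });
}

// Hypothetical helper: groups rows by groupKey, then computes the count,
// total, and mean of the numeric column valueKey within each group.
function summarize(rows, groupKey, valueKey) {
  const groups = new Map();
  for (const row of rows) {
    const stats = groups.get(row[groupKey]) ?? { count: 0, total: 0 };
    stats.count += 1;
    stats.total += Number(row[valueKey]);
    groups.set(row[groupKey], stats);
  }
  return [...groups].map(([group, { count, total }]) => ({
    group,
    count,
    total,
    mean: total / count,
  }));
}

const summary = summarize(parseCsv(csv), "region", "revenue");
for (const { group, total, mean } of summary) {
  console.log(`${group}: total ${total}, mean ${mean}`);
}
// North: total 2000, mean 1000
// South: total 2100, mean 1050
```

Real files often contain quoted fields or missing values, so a dedicated CSV parser would usually be a safer choice than splitting on commas.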