Education
How schools, teachers, and students work with Claude.
Claude for Teachers, now available for U.S. K-12 schools and districts
Starting today, Claude for Teachers is available to U.S. K-12 schools and districts as a free Enterprise offering. It includes premium Claude capabilities such as teaching skills grounded in learning science and a direct connection to academic standards in all 50 states. Claude for Teachers is free for qualifying organizations through July 30, 2028.
Anthropic’s approach to teaching and learning AI
Claude Academy gives users the educational tools they need to learn to use AI effectively. In this post, we explain why we’re launching it and how our own approach to teaching and learning influenced its development.
Introducing Claude for Education
Claude for Education is a version of Claude tailored for higher education institutions. It launches with Learning mode; campus-wide access at Northeastern University, the London School of Economics and Political Science, and Champlain College; and new programs for students.