Enterprise announcements

The latest on how enterprises and partners are adopting and building with Claude, plus other enterprise announcements.

Showing 12 of 17 resources

Article
Dec 18, 2026

Morgan Stanley works with Claude to investigate financial differences and help fund administration

Morgan Stanley worked with Anthropic to create agents that trace information and investigate exceptions, giving finance and fund specialists more time for work that requires their judgment.

Article
Dec 17, 2026

How T-Mobile uses Claude to reimagine the customer experience

From launching new wireless experiences to tackling complex engineering challenges in minutes, T-Mobile is using Claude to improve how it builds technology and to deliver better customer experiences.

Claude Code

Article
Dec 15, 2026

Bringing Salesforce into Claude

Sellers can now research companies, prep for calls, review their pipeline, and draft CRM updates with our new Salesforce in Claude plugin.

Claude Enterprise

Article
Dec 14, 2026

Introducing the reseller program for the Claude Partner Network

Article
Dec 2, 2026

New ways to build with Claude on AWS

Claude Managed Agents for Amazon Bedrock and Claude via AWS AI Factories give customers more choice in how they build agents and where they deploy Claude.

Claude Managed Agents

Article
Nov 12, 2026

J.Crew brings its signature approach to styling to life with Claude

J.Crew's new Style Advisor uses Claude to offer a more personalized way to shop online, with complete looks instead of individual products.

Claude Code

Article
Nov 9, 2026

JPMorganChase expands Claude Code to more employees across the firm

Claude Code

Article
Oct 28, 2026

IDC brings Quanta into Claude and adopts Claude across the company

IDC integrated Claude into its Quanta platform and rolled Claude out across its own business.

Claude Cowork 2 more: Claude Code and Claude Enterprise
Article
Oct 21, 2026

HCLTech joins the Claude Partner Network as a Global Premier partner

HCLTech will bring Claude into the solutions it provides for banks, hospitals, telecom companies, and manufacturers.

Article
Sep 28, 2026

A new approach to agent security with Claude Managed Agents and NVIDIA

Note: This blog has been updated from its original version to include additional technical details on Claude Managed Agents.

Claude Platform

Article
Sep 23, 2026

How CodeRabbit, Power Digital, and ThoughtSpot scale with Snowflake and Vercel on Claude Marketplace

CodeRabbit expanded its Vercel plan through Claude Marketplace, and Power Digital and ThoughtSpot expanded their Snowflake capacity using their existing Anthropic commitment.

Claude Platform

Article
Sep 10, 2026

T. Rowe Price brings more of Claude to its investment process

T. Rowe Price's portfolio managers and analysts are working with Claude and Claude Cowork on fundamental research, and its developers are building investment tools with Claude Code.

Claude apps 2 more: Claude Code and Claude Cowork