Financial services

How banks, investors, and advisors work with Claude.

Showing 11 of 22 resources

Article
May 5, 2026

Deploying Claude across financial services

In this guide, we share how financial services firms are using Claude to compress their most time-consuming work, with customer examples and a practical adoption roadmap.

Claude Cowork 1 more: Claude Enterprise
Article
Apr 30, 2026

How Kepler built verifiable AI for financial services with Claude

A look inside a platform that indexes 26M+ SEC filings, earnings call transcripts, investor relations (IR) presentations, consensus estimates, and private data across 14,000+ companies and 27 global markets, and at how the team behind it built AI that validates every number against the exact filing, page, and line item.

Claude Platform

Article
Feb 24, 2026

Cowork and plugins for finance

New plugins built for how finance actually works, plus cross-app workflows that move with you from Excel to PowerPoint to final deliverable.

Claude Enterprise

Article
Feb 5, 2026

Advancing finance with Claude Opus 4.6

With Claude Opus 4.6, finance teams get better reasoning on complex analyses, cleaner first-pass deliverables, and new tools built for where analysts actually spend their time.

Claude apps

Webinar
On demand

Claude Code for Financial Services: Learn from Boris Cherny, Head of Claude Code

Join Boris Cherny, the inventor of Claude Code, for a hands-on session built for financial services industry (FSI) engineering teams. See live demonstrations…

Claude Code

Article
Oct 30, 2025

How Brex improves code quality and productivity with Claude Code

Learn how Claude Code breaks down barriers between technical and non-technical teams by making programming easier and more accessible.

Claude Code

Article
Oct 30, 2025

Building AI agents for financial services

Financial institutions are deploying autonomous AI systems to improve operations while navigating regulatory complexity and risk. Here's how.

Claude Platform

Webinar
On demand

Advancing Claude for Financial Services

Join us for an exclusive look at how leading financial services institutions are transforming their operations with Claude. See…

Claude apps

Webinar
On demand

Transforming Financial Analysis at scale: How BCI leverages Claude's Financial Analysis solution

Join Anthropic and British Columbia Investment Management Corporation (BCI) for a deep dive into how AI tools like Claude’s…

Claude apps 1 more: MCP
Webinar
On demand

Claude Code in Financial Services: From Analyzing Data to Modernizing Legacy Systems

Join Anthropic's technical leaders and our internal finance team for an exclusive deep dive into how Claude Code transforms…

Claude Code

Webinar
On demand

Transforming the world's largest sovereign wealth fund with Agentic AI: NBIM’s journey with Anthropic and AWS

Discover how Norges Bank Investment Management (NBIM), manager of the world's largest sovereign wealth fund valued at ~$1.8…

Claude Platform
