Government

How public sector teams work with Claude.

Webinar
Upcoming | Jan 27, 2027

Best Practices for Government: Cyber Defense and Incident Response with Claude

Cyber incidents are on the rise, and defenders need to move faster than ever.

Webinar
Upcoming | Jan 20, 2027

Best Practices for Government: Expanding Claude Across Your Department

You can access Claude through your cloud provider, and now you want to bring it to your teams. Where do you start?

Claude Code

Webinar
On demand

Best Practices for Government: IT Modernization with Claude

Hear directly from a government technology leader about modernizing a legacy system with Claude, what they learned, and how peers can do the same securely.

Article
Nov 30, 2026

Verified U.S. public sector cyber defenders can now find and fix hidden vulnerabilities with Claude Mythos in AWS GovCloud

Verified U.S. public sector security teams can now use Claude Mythos 5.2, Opus 5.5, and Sonnet 5.5 for cyber defense in AWS GovCloud (US).

Claude Platform

Article
Sep 30, 2026

Claude for Government is now generally available

Claude Code CLI and Claude for Microsoft 365 are also now available in early access.

Claude Code

Article
Jul 7, 2026

Bringing Claude Code and Claude Cowork to government

Claude Code 1 more: Claude Cowork
Webinar
On demand

Claude Code for State and Local Governments

A live, demo-first session on how state, local, and education (SLED) IT and digital services teams are using Claude Code to understand and safely change…

Claude Code

Article
Apr 2, 2025

Claude on Google Cloud’s Vertex AI: FedRAMP High and IL2 Authorized

Claude is now authorized for FedRAMP High and Impact Level 2 (IL2) workloads on Google Cloud's Vertex AI, enabling federal agencies and defense organizations to use our models while meeting strict compliance requirements.

Claude Platform