Guides

Step-by-step walkthroughs and practical playbooks for getting the most out of Claude.

Showing 11 of 18 resources

Guide
49 min read

The AI investment firm

Drawing on our work with investment firms, we outline best practices for AI adoption and the work Claude takes on for each team.

Guide
38 min read

Claude Science product guide

A practical deployment guide: which Claude surface to use when, and how to roll out Claude Science in a research organization.

Claude Science

Guide
35 min read

The Enterprise AI Transformation Guide for Life Sciences

A step-by-step guide to deploying AI in regulated science, from governance and compliance to pilots that scale.

Claude Enterprise

Guide
28 min read

Claude Cowork product guide

Turn your ideas into decks, docs, and more with Claude: setup, plugins, six workflows, and best practices.

Claude Cowork

Guide
69 min read

Zero Trust for AI Agents

Apply Zero Trust to AI agents: the threat landscape, tiered security controls, and a workflow for deploying agents securely.

Claude Code, MCP

Guide
32 min read

Claude for the legal industry

A practical deployment guide: Claude products for legal teams, real workflow examples, and a phased rollout roadmap.

Claude Enterprise

Guide
24 min read

Claude for the financial industry

A practical deployment guide: Claude products, real-world financial services examples, and a phased rollout roadmap.

Claude Enterprise

Guide
85 min read

The Founder's Playbook: Building an AI-Native Startup

Map the shortest path from idea to exit: how founders use AI at every stage to validate, build, launch, and scale.

Claude Platform, Claude Code

Guide
35 min read

Deploying Claude across your organization: How Anthropic uses Cowork

A practical guide to deploying Claude Cowork: use cases, pilot structure, and lessons from Anthropic and its customers.

Claude Cowork

Guide
34 min read

The Code Modernization Playbook

Transform legacy systems with agentic coding: use cases, ROI, and a phased plan for modernizing with Claude Code.

Claude Code

Guide
34 min read

The Enterprise AI Transformation Guide for Retail

Accelerate your enterprise AI transformation with lessons from retailers already seeing measurable ROI.

Claude Enterprise