Healthcare & life sciences

How care teams, researchers, and life sciences companies work with Claude.

Article
Dec 15, 2026

Making Claude Science easier to use and share

Researchers can now use Claude Science alongside their other projects and tools in Claude.

Claude Science

Article
Nov 10, 2026

How Curative is building a national provider network with agents on Claude

Curative’s deal-making agent negotiates 2,000+ provider contracts a week.

Claude Platform 1 more: Claude Code
Article
Sep 14, 2026

How healthcare organizations use Claude Tag

How Insight Health, Tennr, and Medallion are building human-agent teams with Claude Tag.

Claude Tag

Webinar
On demand

Claude Science AMA: How to accelerate scientific discovery

A scientist's work is scattered across dozens of disconnected tools, databases, and compute environments; every transition…

Claude Science

Article
Apr 28, 2026

Onboarding Claude Code like a new developer: Lessons from 17 years of development

The methodology used to onboard new developers to MacCoss Lab's 700,000-line codebase works on Claude Code, too. Here's how Brendan MacLean, a Claude Developer Ambassador whose lab is part of our Claude for Open Source program, applied it.

Claude Code

Webinar
On demand

Claude Code for Healthcare: How Physicians Build with AI

Healthcare workers are using Claude Code to build tools for patient care. See what they've made, and get your questions answered…

Claude Code

Article
Apr 8, 2026

How Carta Healthcare gets AI to reason like a clinical abstractor

Inside a clinical data abstraction platform that processes 22,000 surgical cases a year, and how the team reached 99% accuracy by getting context engineering right.

Claude Platform

Webinar
On demand

From 0 to 1: How Zingage Built AI-Powered Home Care on Claude

Victor Hunt, Co-founder and CEO, built Zingage from a personal mission into an AI-powered platform serving 400+ home care…

Claude Platform

Article
Oct 30, 2025

Building AI agents for healthcare and life sciences

AI agents are delivering measurable results in healthcare and life sciences while navigating the industry's unique regulatory complexity and safety standards. Here's how.

Claude Platform

Webinar
On demand

Claude for Life Sciences: Accelerating Discovery from Hypothesis to Breakthrough

Join us for an exclusive look at how leading pharmaceutical companies and research institutions are transforming their R&D…

Claude Science