Knowledge work

Research, analysis, documents, and meetings with Claude.

Showing 12 of 83 resources

Article
Oct 6, 2026

Claude now works with Google Docs, Sheets, and Slides

Teams that run on Google Workspace can now bring Claude into their files, or work on those files directly from Claude, using our new add-on and the Google Docs, Sheets, and Slides connectors (in beta).

Claude Enterprise

Article
Sep 29, 2026

Agents you can coach: how Asana builds human-agent teams with Claude

Arnab Bose, Chief Product Officer at Asana, on how Asana runs AI agents as teammates with scoped roles, shared memory, and work that everyone can see.

Claude Platform

Webinar
On demand

Opus 5.5 for Work

Claude Opus 5.5 is now available, and it’s our most capable Opus model for everyday work. It communicates more naturally and it…

Claude apps

Article
Sep 24, 2026

Claude Tag now supports personal connectors in channels

Claude Tag can now use your connectors for requests you make in a channel. Nobody else can use them, and you control how the output is presented.

Claude Tag

Article
Sep 22, 2026

Getting the most out of Opus 5.5 in Claude and Claude Code

How to prompt Opus 5.5, steer a long run, and check your results in Claude apps and Claude Code.

Claude Code 1 more: Claude apps
(opens in new tab)
Article
Sep 17, 2026

Projects redesigned: from folder to conversation

A new experience for Claude projects, now available in beta in Claude Code.

Claude Code

Article
Sep 16, 2026

Claude Cowork and chat are now one Claude

You don’t have to choose where a task goes. Claude does more of the work.

Claude apps 1 more: Claude Cowork
Article
Sep 14, 2026

How healthcare organizations use Claude Tag

How Insight Health, Tennr, and Medallion are building human-agent teams with Claude Tag.

Claude Tag

Webinar
On demand

Getting Started with Claude Design

You don't need to be a designer to build a polished, on-brand deck, one-pager, or prototype. If you have Claude Enterprise, you…

Claude Design

Article
Aug 28, 2026

How Anthropic employees use Claude Tag

Producing customer-ready collateral, compiling weekly issue reports, and running legal review, all where the work already happens.

Claude Tag

Article
Aug 26, 2026

Claude gets its own browser in Cowork

Claude opens its own browser inside the desktop app to navigate sites, read pages, and fill forms.

Claude Cowork 1 more: Claude apps
Article
Aug 26, 2026

Claude in Chrome is generally available

Give Claude a task in your browser, work across tabs, and continue the conversation in the desktop, mobile, and web apps.

Claude Cowork 1 more: Claude apps