Law

How law firms and in-house legal teams work with Claude.

Webinar
Dec 15, 2026

How legal teams can get started with Claude

See how ready-to-use artifacts help your team start quickly and how Claude works in Word and Outlook.

Article
Oct 28, 2026

Introducing artifacts for legal work

Claude for Legal now includes ready-to-use artifacts for legal work. Teams can adapt them with their own data and connectors, then share them across the business.

Claude Enterprise

Article
Aug 17, 2026

How ABC Legal turned every employee into a builder with Claude Managed Agents

With Claude, ABC Legal transformed its AI adoption from scattered experiments into a governed fleet of specialized agents.

Claude Enterprise

Article
Jul 8, 2026

Working at the frontier: How Thomson Reuters builds AI for high-stakes professional work

Joel Hron, CTO at Thomson Reuters, has spent years putting AI inside products trusted by lawyers and accountants. Here is why he considers Claude Fable 5 a critical evolution in what’s possible with AI for knowledge work.

Claude Platform 2 more: Claude Enterprise and Claude Code
Webinar
On demand

How legal teams put Claude to work

Over the last few months, in-house legal teams and firms have put Claude Cowork to work on the documents that eat the week —…

Claude Cowork

Article
May 15, 2026

Deploying Claude across the legal industry

We share how legal professionals use Claude to speed up their most tedious workflows. Topics include which product to use when, new connectors, practice-area plugins, and a three-phase adoption roadmap.

Claude Cowork

Article
May 12, 2026

Claude for the legal industry

Claude Cowork

Webinar
On demand

Claude for Legal teams

Watch Claude Cowork tackle the legal work that eats up your week. We'll show how in-house teams and firms are using Cowork…

Claude Cowork

Article
Dec 8, 2025

How Anthropic's legal team cut review times from days to hours with Claude

Mark Pike, Associate General Counsel, shares how our legal team uses Claude to build workflows that automate repetitive tasks like reviewing marketing content and redlining contracts, with no coding required.

Claude Enterprise