Nonprofit

How nonprofits work with Claude.

Webinar
On demand

Claude for Nonprofits: A Staff Guide to Making Claude Useful on Day One

Most nonprofit staff who use Claude open a chat, get a decent but generic answer, and go back to doing the work by hand.

Claude for Nonprofits

Webinar
On demand

Claude for Nonprofits: An Admin’s Guide to Data Handling and AI Policy

For the admin in charge of your nonprofit's Claude settings: written answers to data-handling questions, plus a one-page AI use policy.

Claude for Nonprofits 1 more: Claude Enterprise
(opens in new tab)
Article
Oct 26, 2026

Expanding Claude for Nonprofits

Our new Claude for Nonprofits plugin gives every verified nonprofit organization skills that take on the operational work stretching small teams across fundraising, marketing, and hiring.

Webinar
On demand

Claude Corps Cohort 2: How to Become a Host Organization

A lot has changed since you applied to host Claude Corps fellows, and we want you to have what you need for what comes next. …

Webinar
On demand

Claude IT Setup for Nonprofits

A working session for the person who administers Claude at your nonprofit, whether that's an IT lead, someone in Security, or the staffer…

Claude for Nonprofits

Webinar
On demand

Cowork for Nonprofits

Cowork is Claude you can hand off work to, not just chat with: you describe what you need, point it at the source material, and…

Claude for Nonprofits 1 more: Claude Cowork
(opens in new tab)
Webinar
On demand

Claude Corps: How to Become a Host Organization

Many nonprofits want to do more with AI, but not all have the resources or support to realize its benefits on their own. Claude…

Claude for Nonprofits

Webinar
On demand

Claude for Nonprofits: Moving Your Workflow Beyond Chat

A live, hands-on session on what comes after chat (Projects, Skills, and Connectors), shown on real nonprofit workflows so you…

Claude for Nonprofits 1 more: Claude apps