Perspectives

Ideas and points of view on where AI is headed, from builders and leaders thinking through what comes next.

Article
Dec 18, 2026

Salesforce’s Meir Amiel on why safeguards belong in architecture

Salesforce's Chief Trust and Infrastructure Officer on protecting more than two decades of customer trust, and the questions security leaders should ask before running frontier AI.

Article
Nov 23, 2026

KPMG's Todd Lohr on AI when your data is also your clients' data

Todd Lohr, KPMG US Vice Chair and Head of Client Technology & Innovation, on adopting frontier AI while building its safeguards, and what that means for a firm that holds its clients' most sensitive data.

Claude Enterprise

Article
Oct 22, 2026

Building agents: When to fold subagents into your main agent loop

When you build agents on Claude Platform, replacing some subagents with progressively disclosed context and tools can improve quality while reducing cost and latency. Here’s when and how to migrate.

Claude Platform

Article
Oct 13, 2026

Uber's CISO on building an insider threat program for AI

Uber's CISO, Philip Martin, on the importance of monitoring and observability for AI agents, and how Uber's open-source tooling works alongside Enterprise Frontier Safeguards.

Article
Oct 8, 2026

How Block orchestrates Claude Fable across thousands of pull requests

Bradley Axen, Head of AI Capabilities at Block, on how his team evaluates new large language models, how Claude Fable 5 orchestrates company-wide code migrations, and why safeguards are critical to deploying frontier intelligence responsibly at scale.

Claude Enterprise

Article
Oct 6, 2026

How Comcast and Booz Allen use Claude Mythos to find exploit chains and secure their codebases

Security teams at Comcast and Booz Allen used Claude Mythos-class models through Project Glasswing to find, validate, and fix vulnerabilities their existing scanners missed.

Article
Sep 29, 2026

Agents you can coach: how Asana builds human-agent teams with Claude

Arnab Bose, Chief Product Officer at Asana, on how Asana runs AI agents as teammates with scoped roles, shared memory, and work that everyone can see.

Claude Platform

Article
Sep 28, 2026

Automating eval design and hillclimbing with Claude

Principles for designing evals and hillclimbing against them without fooling yourself, and how the claude-api skill's build-eval and hillclimb commands put them to work.

Claude Platform

Article
Sep 25, 2026

Using Claude Code: Spending your effort

What effort really is and when to use which level in Claude Code, from my own tests of three builds and a deep dive into Terminal-Bench 3.0 on Opus 5.5 and Fable 5.1.

Claude Code

Article
Sep 24, 2026

Coding sessions are longer and use more context. Claude Opus 5.5 is built with that in mind.

Our latest Opus model is priced and trained to optimize costs for how developers code now.

Claude Code 1 more: Claude Enterprise
Article
Sep 23, 2026

How to prepare for AI-driven code modernization projects

How to organize AI-driven modernization projects for critical systems and regulated enterprises.

Claude Code

Article
Sep 14, 2026

Deploying AI from pilot to production

In this guide, written with Accenture, we share seven considerations for taking enterprise AI from pilot to production, and the decisions leadership needs to make to get there.

Claude Enterprise