Claude Resources

Product updates

The latest news about Claude, including new products, features, and updates.

Article
Dec 21, 2026

Turn ideas into physical objects with Claude 3D Builds

Go from idea to 3D model with Claude 3D Builds, now in beta.

Claude apps

Showing 4 of 195 resources

Article
May 1, 2024

Introducing the Claude Team plan and iOS app

Claude now offers a Team plan with increased usage, plus a free iOS app.

Claude apps

Article
Dec 6, 2023

Long context prompting for Claude 2.1

Claude 2.1 excels at retrieving information across its 200K-token context window, and a simple prompt adjustment raises its retrieval accuracy from 27% to 98%.

Claude apps

Article
Sep 28, 2023

Claude on Amazon Bedrock now available to every AWS customer

Claude is now generally available on Amazon Bedrock.

Claude Platform

Article
Aug 23, 2023

Claude 2 on Amazon Bedrock

Claude 2 is now available on Amazon Bedrock, helping enterprises like LexisNexis, Lonely Planet, and Ricoh USA build secure, scalable AI applications.

Claude Platform

© 2026 Anthropic PBC

Products

  • Claude
  • Claude Code
  • Claude Cowork
  • Claude Duet
  • Claude Tag
  • Claude Science
  • Claude Security
  • Claude Ship
  • Code Review
  • Download app
  • Pricing
  • Log in

Capabilities

  • Artifacts
  • Plugins
  • Skills

Extensions

  • Claude in Chrome
  • Claude for Google Workspace
  • Claude for Microsoft 365

Models

  • Mythos (including Fable)
  • Opus
  • Sonnet
  • Haiku

Enterprise

  • Overview
  • Claude Code for Enterprise

Departments

  • Customer support
  • Cybersecurity
  • Legal
  • Sales

Industries

  • Financial advisors
  • Financial services
  • Government
  • Healthcare
  • Higher education
  • K-12 teachers
  • Life sciences
  • Manufacturing
  • Nonprofits
  • Small business

Programs

  • Campus
  • Frontier Academy
  • Scientists
  • Startups

Developers

  • Developer docs
  • Developer blog
  • Community
  • Console
  • Engineering at Anthropic

Platform

  • Overview
  • Marketplace
  • Claude on AWS
  • Google Cloud
  • Microsoft Foundry
  • Managed Agents

Resources

  • Overview
  • Articles
  • Webinars
  • Changelog
  • Claude partner network
  • Claude Academy
  • Customer stories
  • Events
  • Powered by Claude
  • Service partners

Help and security

  • Availability
  • Check files
  • Regional compliance
  • Report abuse
  • Security and compliance
  • Status
  • Support center

Company

  • Anthropic
  • Careers
  • Policy
  • Research
  • Anthropic news
  • Policy on the AI Exponential
  • Responsible Scaling Policy
  • Transparency

Terms and policies

  • Privacy policy
  • Responsible disclosure policy
  • Terms of service: Commercial
  • Terms of service: Consumer
  • Terms of Service: US K-12
  • Data Processing Agreement: US K-12
  • Usage Policy
