Retail & consumer goods
How retailers and consumer brands work with Claude.
Engineers, agents, and Black Friday: what Shopify learned at peak
As part of our Guest Lecture Series, Farhan Thawar, Shopify's VP and Head of Engineering, shares what Black Friday weekend revealed about the company's systems, people, and agents.
J.Crew brings its signature approach to styling to life with Claude
J.Crew's new Style Advisor uses Claude to offer a more personalized way to shop online, with complete looks instead of individual products.
Building Claude Commerce Agents
AI is rapidly changing commerce, and consumer brands and platforms are moving to respond. In today's webinar, Ali Shazal…
Building commerce agents with Claude
Retailers running shopping agents on Claude have seen carts up to 35% larger and shoppers 60% more likely to complete a purchase.
A guide to the anatomy of effective commerce agents
The architecture, latency and cost techniques, and evaluation practices behind agents that make it easier to buy and sell online.
How leading retailers are turning AI pilots into enterprise-wide transformation
Most enterprise AI initiatives start strong and stall fast. Our new guide documents what the organizations pulling ahead are doing differently.