Claude Resources

Sales and GTM

Selling, marketing, and growing revenue with Claude.

Article
Dec 15, 2026

Bringing Salesforce into Claude

Sellers can now research companies, prep for calls, review pipeline, and draft CRM updates with our new Salesforce in Claude plugin.

Claude Enterprise

Showing 3 of 14 resources

Webinar
On demand

How Anthropic’s sales team run their week with Cowork

Two members of Anthropic's sales team, Travis Bryant, Head of US Mid-Market GTM, and Brittney Tong, Growth Account Executive,…

Claude Cowork

Article
May 20, 2026

How an Anthropic sales leader uses Claude Cowork to run a 4,000-account book

Travis Bryant, Head of US Mid-Market GTM at Anthropic, shares how he uses Claude Cowork to prepare customer briefs, pull weekly forecasts, and score 4,000 accounts overnight, a territory-scoring job that used to take cross-functional teams hundreds of hours.

Claude Cowork

Article
Jan 26, 2026

How Anthropic's Growth Marketing team cut ad creation time from 30 minutes to 30 seconds with Claude Code

Austin Lau, a growth marketer at Anthropic, shares how he went from never having opened a terminal to building Figma plugins and automated ad-generation workflows without writing a single line of code.

Claude Enterprise

© 2026 Anthropic PBC
