Claude Resources

Small business

Running and growing a small business with Claude.

Article
Dec 8, 2026

Bringing QuickBooks Financial Platform into Claude

Intuit’s QuickBooks and Accountant Suite plugins let businesses and accountants manage their books in Claude and review changes before they’re saved.

Claude

Article
Sep 15, 2026

Claude for Small Business launches new workflows, integrations, and training programs

We’re releasing new Claude for Small Business workflows and integrations to help owners run and grow their businesses. We’re also kicking off the next leg of our Claude SMB Tour, with free partner webinars and community-run workshops.

Claude for Small Business

Article
Sep 10, 2026

What 1,000 small business owners taught us about AI

Lina Ochman, Head of U.S. SMB at Anthropic, shares what she learned during our Claude SMB Tour and what’s next for the program.

Claude for Small Business

© 2026 Anthropic PBC

Products

  • Claude
  • Claude Code
  • Claude Cowork
  • Claude Duet
  • Claude Tag
  • Claude Science
  • Claude Security
  • Claude Ship
  • Code Review
  • Download app
  • Pricing
  • Log in

Capabilities

  • Artifacts
  • Connectors
  • Plugins
  • Skills

Extensions

  • Claude in Chrome
  • Claude for Google Workspace
  • Claude for Microsoft 365

Models

  • Mythos (including Fable)
  • Opus
  • Sonnet
  • Haiku

Enterprise

  • Overview
  • Claude Code for Enterprise

Departments

  • Customer support
  • Cybersecurity
  • Legal
  • Sales

Industries

  • Financial advisors
  • Financial services
  • Government
  • Healthcare
  • Higher education
  • K-12 teachers
  • Life sciences
  • Manufacturing
  • Nonprofits
  • Small business

Programs

  • Campus
  • Frontier Academy
  • Scientists
  • Startups

Developers

  • Developer docs
  • Developer blog
  • Community
  • Console
  • Engineering at Anthropic

Platform

  • Overview
  • Marketplace
  • Claude on AWS
  • Google Cloud
  • Microsoft Foundry
  • Managed Agents

Resources

  • Overview
  • Articles
  • Webinars
  • Changelog
  • Claude partner network
  • Claude Academy
  • Customer stories
  • Events
  • Powered by Claude
  • Service partners

Help and security

  • Availability
  • Check files
  • Regional compliance
  • Report abuse
  • Security and compliance
  • Status
  • Support center

Company

  • Anthropic
  • Careers
  • Policy
  • Research
  • Anthropic news
  • Policy on the AI Exponential
  • Responsible Scaling Policy
  • Transparency

Terms and policies

  • Privacy policy
  • Responsible disclosure policy
  • Terms of service: Commercial
  • Terms of service: Consumer
  • Terms of Service: US K-12
  • Data Processing Agreement: US K-12
  • Usage Policy
