Startups

Building and growing a startup with Claude.

Article
Nov 13, 2026

The Claude Tag guide for startups

How leading startups use Claude Tag to ship faster and scale operations.

Claude Tag

Article
Nov 10, 2026

How Curative is building a national provider network with agents on Claude

Curative’s deal-making agent negotiates 2,000+ provider contracts a week.

Claude Platform 1 more: Claude Code
Article
Oct 6, 2026

We’re expanding the Claude Startups program to help founders build

Article
Oct 5, 2026

How Cresta turned CX expertise into an agent builder on the Claude Agent SDK

See how Cresta built Conductor, an agent that builds other agents, on the Claude Agent SDK, and how the team evaluates it with every new Claude model.

Claude Platform

Article
Aug 20, 2026

The Claude Code guide for startups

How fast-growing startups use Claude Code to ship: five operating principles drawn from interviews with more than a dozen companies.

Claude Code

Webinar
On demand

Startup Builds: Getting Started with Loops

Join Mark Nowicki from Anthropic’s Applied AI team for a live session on the four loop patterns in Claude Code, and which one to…

Claude Code

Article
Jul 22, 2026

How Outtake built a cyber investigator on Claude

How Outtake keeps multi-hour agent sessions on track to uncover attack network operations.

Claude Code 1 more: Claude Platform
Article
May 14, 2026

The founder’s playbook: Building an AI-native startup

We share how founders are using AI at every stage of the startup journey, with practical exercises, frameworks, and prompts for using Claude.

Claude Cowork 3 more: Claude Platform, Claude Code, and Claude apps
Webinar
On demand

From 0 to 1: How Zingage Built AI-Powered Home Care on Claude

Victor Hunt, co-founder and CEO, built Zingage from a personal mission into an AI-powered platform serving 400+ home care…

Claude Platform

Article
Nov 17, 2025

How three YC startups built their companies with Claude Code

From non-technical founders winning government contracts to solo devs building at scale, here’s how agentic coding is rewriting the startup playbook.

Claude Code

Article
Nov 3, 2025

Building AI agents for startups

For resource-constrained startups, AI agents handle complex processes autonomously, freeing up founder time, providing expert-level capabilities, and maintaining quality while the team moves fast.

Claude Platform