Videos
Watchable demos, talks, and tutorials from the teams building and using Claude.
Featured resource 1 of 5: Claude Code Review, explained
Showing 5 of 64 resources
Video
Claude Fable 5: working at the frontier
We asked 5 teams what’s now possible with Claude Fable 5.
Video
How Squidsoup makes art installations with Claude
Squidsoup is a collective of artists and designers who make immersive experiences with sound, light and space.
Video
The future of work with @Claude
"In the past, you had to open Claude and ask. With Claude Tag, Claude jumps in."
Claude Tag 1 more: Claude Code
Video
Introducing Claude Science (now in beta)
Introducing Claude Science, a new research app from Anthropic now in public beta.
Claude Science
Video
How Spotify runs agents across 20M+ lines of code, with Niklas Gustavsson
At Spotify, employees can describe an idea and have Claude build a working prototype in an hour or two.
Claude Code 1 more: Claude Cowork