Webinars

Live and recorded sessions with Anthropic and customer teams: demos, deep dives, Q&A, and practical takeaways.

Showing 7 of 134 resources

Webinar
On demand

Building the future of AI coding with MCP in VS Code and Claude

Discover how VS Code's full MCP implementation unlocks powerful AI coding workflows with Claude. This technical deep dive covers…

MCP

Webinar
On demand

Scaling development with remote agents: Best practices and deep dive with Augment Code

Join Augment Code and Anthropic for an exclusive technical deep dive into how remote agents are transforming software…

Claude Platform

Webinar
On demand

How Cursor is pioneering new coding frontiers with Claude Opus 4

Hear how Cursor is transforming software development with its AI code editor, powered by frontier models like Claude Opus 4.…

Claude Platform

Webinar
On demand

Transforming the world's largest sovereign wealth fund with Agentic AI: NBIM's journey with Anthropic and AWS

Discover how Norges Bank Investment Management (NBIM), manager of the world's largest sovereign wealth fund valued at ~$1.8…

Claude Platform

Webinar
On demand

Claude Code Live: Origin story, live demos, & best practices

Join the creators of Claude Code for a behind-the-scenes look at Anthropic's first AI agent. In this technical session, you'll…

Claude Code

Webinar
On demand

AI agents in the Enterprise: Leadership lessons and demos from Box and Anthropic

Join us for a technical deep dive into AI agents with leaders from Anthropic and Box. You'll get practical leadership lessons on…

Claude Platform

Webinar
On demand

Claude for Work: Unlocking the power of Claude with Research and the Google Workspace integration

Join us for an exclusive look at Claude's newest capabilities: Research and the Google Workspace integration. In this session,…

Claude apps

Webinar series